# Brightline Motion - WALKED (2025)

Robotics integrator, $61M rev. LOI signed at 10.1x; walked during confirmatory
diligence.

What killed it: ERP + MES integration scoped at 6mo; vendor quotes came back at
14-18mo (roughly 2.3-3x the scoped timeline). Synergy case evaporated. $1.8M
dead-deal cost.

Lesson: integration risk is the silent killer. Any target with bespoke internal
systems gets an integration-complexity score BEFORE LOI. Weight this heavily.
