# Keswick Drives - PASSED (2025)

Variable-frequency drive OEM, $28M revenue. Passed on the deal at investment committee (IC).

Why: 38% of revenue from one automotive customer, contract up for renewal in 11 months.
Management couldn't support the renewal probability beyond "we think it's fine."

Lesson: customer concentration >30% with near-term renewal = automatic HOLD
until renewal clears, regardless of multiple.
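
A minimal sketch of that rule as a screening check. The 30% threshold comes from
the lesson, and all names below are hypothetical.

```python
CONCENTRATION_LIMIT = 0.30  # from the lesson: strictly more than 30% of revenue


def concentration_hold(top_customer_share: float,
                       renewal_near_term: bool,
                       renewal_cleared: bool = False) -> bool:
    """Hypothetical helper: True means automatic HOLD."""
    # The HOLD lasts only until the renewal clears.
    if renewal_cleared:
        return False
    # Both conditions must be met: high concentration and a near-term renewal.
    return (top_customer_share > CONCENTRATION_LIMIT
            and renewal_near_term)


# Keswick: 38% of revenue from one customer, renewal in 11 months.
keswick_hold = concentration_hold(0.38, True)  # True
```

The multiple is left out of the inputs on purpose, so price cannot override the
HOLD. For Keswick, 38% of $28M is about $10.6M riding on one renewal.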
