# Tessaro Controls - CLOSED (2024)

Mid-market PLC/SCADA vendor, $42M revenue. Acquired at 8.9x EV/EBITDA.

What worked: founder stayed 18mo, channel overlap with platform was real,
cross-sell hit 140% of plan in Y1.

Lesson: when management retention is contractually locked AND channel overlap is
provable in diligence, lean PURSUE even at a top-of-range multiple.
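
One way to read the lesson as a screening rule: a minimal sketch, with all names
(`Diligence`, `lean`, the fields) hypothetical. It assumes "top-of-range" means at
or below the range ceiling, and that the lesson gives no signal in any other case.

```python
from dataclasses import dataclass
from typing import Optional


@dataclass(frozen=True)
class Diligence:
    """Hypothetical summary of diligence findings for one target."""
    retention_locked: bool   # management retention is contractual
    overlap_provable: bool   # channel overlap shown in diligence
    multiple: float          # asking EV/EBITDA
    range_top: float         # assumed ceiling of the acceptable multiple range


def lean(d: Diligence) -> Optional[str]:
    """Hypothetical helper: return "PURSUE" if the lesson applies, else None."""
    # Both conditions are required; either one alone is not enough.
    both_hold = d.retention_locked and d.overlap_provable
    # Assumption: the lesson covers multiples up to and including the ceiling.
    if both_hold and d.multiple <= d.range_top:
        return "PURSUE"
    return None  # no signal from this lesson, not a rejection


# range_top=9.0 is a placeholder, not a figure from the Tessaro deal.
example = Diligence(True, True, multiple=8.9, range_top=9.0)
print(lean(example))  # PURSUE
```

Returning `None` instead of a negative call keeps the rule one-directional: it
can argue for a deal but not against one.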
